---
title: Claude API calls that fail from limited sandboxes
url: https://platform.claude.com/docs/en/managed-agents/limited-sandbox-api-calls/rejected-calls
description: The Claude API calls that fail from limited cloud sandboxes, their errors, when the errors apply, and related calls that are not affected.
featureMetadata:
  topic:
    title: Managed Agents
    url: https://platform.claude.com/docs/en/managed-agents/overview
  status: beta
  betaHeader: managed-agents-2026-04-01
---

The calls in the following tables fail from a `limited` cloud sandbox. The tables do not list every call that the API rejects. For definitions of “the session’s organization” and “another organization,” see [How the Claude API restrictions work](https://platform.claude.com/docs/en/managed-agents/limited-sandbox-api-calls#how-the-claude-api-restrictions-work).

## When the errors apply

Before December 14, 2026, only the errors marked “already fails” apply. Starting on that date, the other errors reach sandboxes in stages, so move a listed call out of the sandbox even if it still works.
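
The timing rule can be sketched as a small function. This is a minimal illustration, not part of any SDK: the function name and its return values are hypothetical. It assumes that, from the start date on, any error without the “already fails” marker might have reached your sandbox, because this page does not give a schedule for the stages.

```python
from datetime import date

# Date from which the remaining errors reach sandboxes in stages.
ROLLOUT_START = date(2026, 12, 14)


def error_state(already_fails: bool, today: date) -> str:
    """Hypothetical helper: report whether a listed error applies on a date."""
    if already_fails:
        return "applies"
    if today < ROLLOUT_START:
        return "not yet"
    # Assumption: the stage for a given sandbox is unknown, so treat the
    # error as possible from the start date on.
    return "may apply"


print(error_state(already_fails=False, today=date(2026, 12, 14)))  # may apply
```

None of the three results is a reason to keep the call in the sandbox. “Not yet” only means that the call can still succeed on that date.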

## Calls that fail with a key from any organization

Where a cell lists two errors, the call can return either one.

| What the call does | Error with a key from the session’s organization | Error with a key from another organization |
| ----- | ----- | ----- |
| Redeems a [fallback credit](https://platform.claude.com/docs/en/build-with-claude/fallback-credit) (some Messages API requests) | 400 | 400 or 403 |
| Creates or updates agents, sessions, environments, or [deployments](https://platform.claude.com/docs/en/managed-agents/scheduled-deployments) | 400 | 400 or 403 |
| Sends session events, or runs or unpauses a deployment | 400 | 400 or 403 |
| [Adds a file](https://platform.claude.com/docs/en/managed-agents/files#managing-files-on-a-running-session) to a session or [rotates a repository’s token](https://platform.claude.com/docs/en/managed-agents/github#managing-repositories-on-a-running-session) | 400 | 400 or 403 |
| Creates or updates an `mcp_oauth` [vault credential](https://platform.claude.com/docs/en/managed-agents/vaults) and includes a `refresh` (csharp, go: `Refresh`) block | 403 (already fails) | 403 (already fails) |
| Creates an `mcp_oauth` or `static_bearer` vault credential or updates its `auth` (csharp, go: `Auth`), with no `refresh` (csharp, go: `Refresh`) block | 403 (starts at a later date) | 403 |
| Creates an `environment_variable` vault credential or updates its `auth` (csharp, go: `Auth`) | 403 (starts at a later date) | 403 |
| Creates or updates a vault, or creates or updates a vault credential in any other way, such as a change to only its `display_name` (java, php: `displayName`; csharp, go: `DisplayName`) or `metadata` (csharp, go: `Metadata`) | 403 (starts at a later date) | 403 |
| [Validates an `mcp_oauth` vault credential](https://platform.claude.com/docs/en/managed-agents/vaults#diagnose-an-o-auth-refresh-failure) | 400 (already fails) | 400 or 403 (already fails) |
| Creates, updates, or deletes [memory stores](https://platform.claude.com/docs/en/managed-agents/memory) or memories, archives a memory store, or redacts a memory version | 403 (already fails) | 403 (already fails) |
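
To check a failed call against this table in code, you could store the status codes as a lookup. The following is a minimal sketch: the row labels and the function name are hypothetical, the four rows that create or update vaults and vault credentials share one label because they list the same status code, and the sketch ignores when each error starts.

```python
# Hypothetical row labels, not API identifiers.
# Each value is (codes with a key from the session's organization,
#                codes with a key from another organization).
ANY_ORG_ERRORS = {
    "redeem_fallback_credit": ({400}, {400, 403}),
    "write_agent_session_environment_deployment": ({400}, {400, 403}),
    "send_event_or_run_deployment": ({400}, {400, 403}),
    "add_file_or_rotate_token": ({400}, {400, 403}),
    "write_vault_or_credential": ({403}, {403}),
    "validate_mcp_oauth_credential": ({400}, {400, 403}),
    "write_memory": ({403}, {403}),
}


def matches_table(row: str, same_org: bool, status: int) -> bool:
    """Hypothetical helper: is this status one that the table lists for the row?"""
    same_org_codes, other_org_codes = ANY_ORG_ERRORS[row]
    return status in (same_org_codes if same_org else other_org_codes)


print(matches_table("send_event_or_run_deployment", same_org=True, status=403))   # False
print(matches_table("send_event_or_run_deployment", same_org=False, status=403))  # True
```

The values are sets because a call can return either of two errors. A match is consistent with the restriction but does not prove it, because a 400 or 403 can have other causes.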

## Calls that fail with a key from another organization

In addition to the calls in the previous table, these calls fail when another organization owns the key. “Other” means calls that no earlier row in either table lists.

| Call from the sandbox | Error |
| ----- | ----- |
| File upload and download requests | 404 |
| Other Files API requests, and Messages API, Message Batches API, Models API, and similar requests | 403 |
| Other requests for agents, sessions, environments, or deployments, including reads | 403 |
| Requests that read or archive vaults or vault credentials | 403 |
| Requests that read memory stores, memories, or memory versions | 403 |
| Requests that [trigger a Claude Code routine](https://platform.claude.com/docs/en/api/claude-code/routines-fire) (the routine’s token counts as the key), even if you trust the organization | 403 |
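
Because “Other” excludes earlier rows, row order matters: a file upload returns 404 even though it is also a Files API request. The following is a minimal sketch of that first-match reading. The resource labels, action labels, and function name are hypothetical, and the sketch leaves out the “similar requests” that the table does not name.

```python
from typing import Optional

# Hypothetical labels for resources whose remaining requests return 403.
ALWAYS_403 = {
    "files", "messages", "message_batches", "models",
    "agents", "sessions", "environments", "deployments",
}
VAULTS = {"vaults", "vault_credentials"}
MEMORY = {"memory_stores", "memories", "memory_versions"}


def other_org_error(
    resource: str, action: str, in_previous_table: bool = False
) -> Optional[int]:
    """Hypothetical helper: return this table's status code, or None if no row matches."""
    if in_previous_table:
        return None  # The previous table takes precedence.
    if resource == "files" and action in {"upload", "download"}:
        return 404  # Checked before the general Files API row.
    if resource in ALWAYS_403:
        return 403
    if resource in VAULTS and action in {"read", "archive"}:
        return 403
    if resource in MEMORY and action == "read":
        return 403
    if resource == "routines" and action == "trigger":
        return 403
    return None


print(other_org_error("files", "upload"))  # 404
print(other_org_error("agents", "read"))   # 403
```

A `None` result does not mean that the call succeeds, because the tables do not list every call that the API rejects.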

## Calls that these errors do not affect

With a key from the session’s organization, the errors in the tables do not affect calls such as these:

* Requests that read or archive agents, sessions, environments, or deployments
* Requests that delete sessions or environments
* Requests that read or delete session resources
* Requests that read, archive, or delete vaults or vault credentials

<Warning>
  Do not archive or delete a vault or a vault credential from the sandbox in order to replace it. After that call, the credential (or every credential in the vault) can’t be used again, and creating the replacement [can fail with any key](https://platform.claude.com/docs/en/managed-agents/limited-sandbox-api-calls/rejected-calls#calls-that-fail-with-a-key-from-any-organization). Make both calls from your own machine, CI, or servers.
</Warning>
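
The list and the warning above can be combined into one check that sandbox code runs before a call. This is a minimal sketch that assumes a key from the session’s organization. The labels, the function name, and the `to_replace` flag are hypothetical.

```python
# Hypothetical labels for the calls listed as not affected.
# Assumption: the key belongs to the session's organization.
UNAFFECTED = {
    "agents": {"read", "archive"},
    "sessions": {"read", "archive", "delete"},
    "environments": {"read", "archive", "delete"},
    "deployments": {"read", "archive"},
    "session_resources": {"read", "delete"},
    "vaults": {"read", "archive", "delete"},
    "vault_credentials": {"read", "archive", "delete"},
}


def ok_in_sandbox(resource: str, action: str, to_replace: bool = False) -> bool:
    """Hypothetical helper: True if the call is listed and is not half of a replacement."""
    if action not in UNAFFECTED.get(resource, set()):
        return False  # Not listed on this page as unaffected.
    removes_credentials = (
        resource in {"vaults", "vault_credentials"}
        and action in {"archive", "delete"}
    )
    # The removal is not affected, but creating the replacement can fail.
    return not (removes_credentials and to_replace)


print(ok_in_sandbox("vault_credentials", "delete"))                   # True
print(ok_in_sandbox("vault_credentials", "delete", to_replace=True))  # False
```

The check returns `False` for any call that the list does not name. That is a conservative choice, because the list is not complete.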

The memory store rows in the tables apply only to Claude API calls. The agent can still read and write files in the memory stores mounted under `/mnt/memory/`, as each store’s access mode allows. For how mounts work, see [How the agent accesses memory](https://platform.claude.com/docs/en/managed-agents/memory#how-the-agent-accesses-memory).
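
For example, code in the sandbox can write to a mounted store with ordinary file operations and make no API call. The following is a minimal sketch: the function name, store directory, and file name are hypothetical.

```python
from pathlib import Path


def write_memory_file(
    store_dir: str, name: str, text: str, root: Path = Path("/mnt/memory")
) -> None:
    """Hypothetical helper: write a file in a mounted store."""
    (root / store_dir / name).write_text(text, encoding="utf-8")
```

A call such as `write_memory_file("my-store", "notes.md", "Prefer small commits.")`, with a hypothetical store directory, writes the file when the store’s access mode allows it.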

## Credentials other than API keys

The result for the calls in the tables depends on the kind of credential:

* **Claude API access tokens:** These fail in the same cases as API keys.
* **Self-hosted worker credentials:** A [self-hosted worker](https://platform.claude.com/docs/en/managed-agents/self-hosted-sandboxes-workers) that runs inside a `limited` cloud sandbox sends its tool results as session events. These calls fail with the errors in the session events row of [Calls that fail with a key from any organization](https://platform.claude.com/docs/en/managed-agents/limited-sandbox-api-calls/rejected-calls#calls-that-fail-with-a-key-from-any-organization).
* **Other Claude credentials from another organization:** These also fail on every call in the tables.
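
The three cases above can be sketched as one decision. The credential labels, function name, and parameters are hypothetical. The sketch assumes that the call appears in one of the tables, that a worker’s call is a tool result, and that the errors have already reached the sandbox.

```python
from typing import Optional


def credential_fails(kind: str, same_org: bool, api_key_fails: bool) -> Optional[bool]:
    """Hypothetical helper for a call that appears in the tables.

    api_key_fails: whether an API key from the same organization as this
    credential fails on the call. Returns None if this page states no result.
    """
    if kind == "access_token":
        return api_key_fails  # Same cases as API keys.
    if kind == "self_hosted_worker":
        # Assumption: the call is a tool result. Tool results are session
        # events, which fail with a key from any organization.
        return True
    if kind == "other" and not same_org:
        return True  # Fails on every call in the tables.
    return None


print(credential_fails("other", same_org=True, api_key_fails=False))  # None
```

The `None` result covers other Claude credentials from the session’s organization, which this section does not describe.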

## More on Claude API restrictions

<CardGroup cols={3}>
  <Card title="Claude API restrictions in limited sandboxes" icon="shield" href="https://platform.claude.com/docs/en/managed-agents/limited-sandbox-api-calls">
    Check whether the restrictions affect your sandbox code
  </Card>

  <Card title="Move Claude API calls out of limited sandboxes" icon="arrow-right" href="https://platform.claude.com/docs/en/managed-agents/limited-sandbox-api-calls/migration">
    Find the calls in your sandbox code and move them
  </Card>

  <Card title="Troubleshoot Claude API calls from limited sandboxes" icon="wrench" href="https://platform.claude.com/docs/en/managed-agents/limited-sandbox-api-calls/troubleshooting">
    Match an error to its cause and fix
  </Card>
</CardGroup>