---
title: Move Claude API calls out of limited sandboxes
url: https://platform.claude.com/docs/en/managed-agents/limited-sandbox-api-calls/migration
description: Find the keys and Claude API calls in your limited cloud sandboxes, move the calls out, and remove other organizations' keys.
featureMetadata:
  topic:
    title: Managed Agents
    url: https://platform.claude.com/docs/en/managed-agents/overview
  status: beta
  betaHeader: managed-agents-2026-04-01
---

## Who needs to migrate

Follow these steps if code in your `limited` cloud sandbox calls the Claude API, because the API rejects some calls from these sandboxes. Before December 14, 2026, the API still accepts many of the [Claude API calls that fail from limited sandboxes](https://platform.claude.com/docs/en/managed-agents/limited-sandbox-api-calls/rejected-calls), so move those calls before that date.

When you follow the steps, include Claude API access tokens and other Claude credentials, not only API keys. [Credentials other than API keys](https://platform.claude.com/docs/en/managed-agents/limited-sandbox-api-calls/rejected-calls#credentials-other-than-api-keys) can also fail on the listed calls.

## Find and move the calls

<Steps>
  <Step title="Find the keys and the code that uses them">
    Search the files, repositories, agent prompts, and deployments that your sessions use for these strings:

    | Credential | Search for |
    | ----- | ----- |
    | API keys and Claude Code routine tokens | `ANTHROPIC_API_KEY`, `sk-ant-`, `claude_code/routines` |
    | Claude API access tokens | `ANTHROPIC_AUTH_TOKEN`, `ANTHROPIC_PROFILE`, `fdrl_` |
    | Self-hosted worker credentials | `ANTHROPIC_ENVIRONMENT_KEY`, `ANTHROPIC_WORK_SECRET` |

    For where the SDK reads access tokens, see [Credential precedence](https://platform.claude.com/docs/en/manage-claude/wif-reference#credential-precedence).

    Also check your [vault credentials](https://platform.claude.com/docs/en/managed-agents/vaults) for API keys from any Claude organization. Then, for each key, find the sandbox code that uses it to call the Claude API.
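
    The following minimal sketch shows one way to search local files for the strings in the table. It assumes that you have local copies of the files, prompts, and deployment configuration to check. The `find_matches` helper is hypothetical, and it doesn’t cover vault credentials or Git history.

```python
import sys
from pathlib import Path

# Search strings from the table in this step, grouped by credential type.
SEARCH_TERMS = {
    "API key or routine token": ["ANTHROPIC_API_KEY", "sk-ant-", "claude_code/routines"],
    "access token": ["ANTHROPIC_AUTH_TOKEN", "ANTHROPIC_PROFILE", "fdrl_"],
    "worker credential": ["ANTHROPIC_ENVIRONMENT_KEY", "ANTHROPIC_WORK_SECRET"],
}


def find_matches(root):
    """Hypothetical helper: yield (path, line number, credential type, term) per hit."""
    for path in sorted(Path(root).rglob("*")):
        # Skip directories and Git's internal storage.
        if not path.is_file() or ".git" in path.parts:
            continue
        try:
            text = path.read_text(encoding="utf-8", errors="replace")
        except OSError as error:
            print(f"skipped {path}: {error}", file=sys.stderr)
            continue
        for number, line in enumerate(text.splitlines(), start=1):
            for kind, terms in SEARCH_TERMS.items():
                for term in terms:
                    if term in line:
                        yield path, number, kind, term


if __name__ == "__main__":
    # Pass one or more directories as arguments.
    for directory in sys.argv[1:]:
        for path, number, kind, term in find_matches(directory):
            # Print the location and search term only, never the matching line.
            print(f"{path}:{number}: {kind} ({term})")
```

    The sketch prints the location and the search term instead of the matching line, so key values stay out of your terminal and CI logs.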
  </Step>

  <Step title="Check which organization owns each key">
    <Warning>
      Do not test a token that your code sends to a `/v1/claude_code/routines/` URL. It is a Claude Code routine token, and a valid request starts a run.
    </Warning>

    Find the ID of the organization that owns each key:

    * **A routine token:** It belongs to the claude.ai organization that owns the routine. Switch to that organization and find the **Organization ID** in [claude.ai > Settings > Account](https://claude.ai/settings/account), or ask the routine’s owner.
    * **Any other key:** Call the Claude API from outside the sandbox and read the `anthropic-organization-id` [response header](https://platform.claude.com/docs/en/api/overview#response-headers).

    Next, find the **Organization ID** of the session’s organization (the one that runs the session) in [Organization settings](https://platform.claude.com/settings/organization) in the Claude Console. If the two IDs differ, treat the key as another organization’s key, unless its owner is one of your [trusted organizations](https://platform.claude.com/docs/en/managed-agents/limited-sandbox-api-calls/migration#trust-another-organization). A routine token from a trusted organization still counts as another organization’s key.
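
    For a key that isn’t a routine token, the header check might look like the following sketch, run from outside the sandbox. It assumes that the read-only `GET /v1/models` endpoint returns the `anthropic-organization-id` header and that access tokens are sent as bearer tokens. The function names and the `KEY_TO_CHECK` variable are hypothetical.

```python
import os
import urllib.error
import urllib.request

# Assumption: this read-only endpoint returns the organization header.
PROBE_URL = "https://api.anthropic.com/v1/models"
ORG_HEADER = "anthropic-organization-id"


def build_request(credential, is_access_token=False):
    """Hypothetical helper: build a GET request that authenticates with the credential."""
    headers = {"anthropic-version": "2026-10-21"}
    if is_access_token:
        # Assumption: access tokens go in a bearer Authorization header.
        headers["authorization"] = f"Bearer {credential}"
    else:
        headers["x-api-key"] = credential
    return urllib.request.Request(PROBE_URL, headers=headers)


def organization_id(credential, is_access_token=False, opener=urllib.request.urlopen):
    """Hypothetical helper: return the header value, or None if the response lacks it."""
    request = build_request(credential, is_access_token)
    try:
        with opener(request, timeout=30) as response:
            return response.headers.get(ORG_HEADER)
    except urllib.error.HTTPError as error:
        # Check the error response for the header too.
        return error.headers.get(ORG_HEADER)


if __name__ == "__main__":
    # KEY_TO_CHECK is a hypothetical variable. Do not set it to a routine token.
    key = os.environ.get("KEY_TO_CHECK")
    if key:
        print(organization_id(key))
```

    If the function returns `None`, the owner is still unknown, so confirm it another way before you decide what to do with the key.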
  </Step>

  <Step title="List the calls to move">
    Include these calls from the sandbox, even if they still work:

    * Each call that uses another organization’s key
    * Each call in [Calls that fail with a key from any organization](https://platform.claude.com/docs/en/managed-agents/limited-sandbox-api-calls/rejected-calls#calls-that-fail-with-a-key-from-any-organization)
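
    The following sketch combines these two rules with the ownership check from step 2. It assumes that you record one entry per call and set `fails_for_any_org` by hand from the linked list. The `Call` type, its fields, and the sample names and IDs are hypothetical.

```python
from dataclasses import dataclass


@dataclass(frozen=True)
class Call:
    """Hypothetical record of one Claude API call made from the sandbox."""
    location: str            # Where the sandbox code makes the call
    key_org_id: str          # Organization that owns the credential
    uses_routine_token: bool
    fails_for_any_org: bool  # Set by hand from the list of calls that always fail


def uses_other_org_key(call, session_org_id, trusted_org_ids):
    if call.key_org_id == session_org_id:
        return False
    # A routine token from a trusted organization still counts as another organization's key.
    return call.uses_routine_token or call.key_org_id not in trusted_org_ids


def calls_to_move(calls, session_org_id, trusted_org_ids):
    """Return the calls that match either rule in this step."""
    return [
        call for call in calls
        if call.fails_for_any_org
        or uses_other_org_key(call, session_org_id, trusted_org_ids)
    ]


# Hypothetical inventory: "session" runs the session, and "partner" is trusted.
inventory = [
    Call("a.py:10", "session", False, False),
    Call("b.py:20", "session", False, True),
    Call("c.py:30", "partner", False, False),
    Call("d.py:40", "partner", True, False),
    Call("e.py:50", "vendor", False, False),
]
to_move = calls_to_move(inventory, "session", {"partner"})
print([call.location for call in to_move])  # ['b.py:20', 'd.py:40', 'e.py:50']
```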
  </Step>

  <Step title="Move the calls out of the sandbox">
    <Warning>
      Do not replace another organization’s key with an API key or access token from the session’s organization. The agent’s tool settings, approvals, and budget do not apply to calls that sandbox code makes with such a credential.
    </Warning>

    How you replace a call depends on what it does:

    * **Calls whose result the agent needs during the session:** Make them from a narrow [custom tool](https://platform.claude.com/docs/en/managed-agents/tools#custom-tools) that your application runs and whose input it checks. For more on such tools, see the security guide’s [Keep untrusted input away from powerful tools](https://platform.claude.com/docs/en/managed-agents/secure-deployment#keep-untrusted-input-away-from-powerful-tools) section.
    * **Calls that pass work between agents:** You can use [multiagent orchestration](https://platform.claude.com/docs/en/managed-agents/multiagent-orchestration#how-it-works) instead if the agents can run in the session’s organization and safely share one sandbox, its files, and its vault credentials. Otherwise, use another option in this list.
    * **Calls from a self-hosted worker:** Run the [self-hosted worker](https://platform.claude.com/docs/en/managed-agents/self-hosted-sandboxes-workers) on your own infrastructure.
    * **All other calls, including calls that save vault credentials:** Make them from your own machine, CI, or servers. Do not archive or delete a vault or a vault credential from the sandbox in order to replace it. If the archive or delete call succeeds, the old vault credential can’t be used again, even if the call that saves its replacement fails.

    If you can’t move a call, check whether you can [trust the organization that owns its credential](https://platform.claude.com/docs/en/managed-agents/limited-sandbox-api-calls/migration#trust-another-organization) instead.
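
    For the custom tool option, the following minimal sketch shows the part that runs in your application: it checks the tool input, then calls the Messages API with a key that never enters the sandbox. The `summarize_text` tool, its input limit, and the `TOOL_API_KEY` and `TOOL_MODEL` variables are hypothetical. The sketch leaves out how your application receives the tool call and returns the result to the session.

```python
import json
import os
import urllib.request

MESSAGES_URL = "https://api.anthropic.com/v1/messages"
MAX_CHARS = 20_000  # Hypothetical limit; choose one that fits your task.


def check_input(tool_input):
    """Accept only {"text": <non-empty string>} and return the text."""
    if not isinstance(tool_input, dict) or set(tool_input) != {"text"}:
        raise ValueError("input must contain only the 'text' field")
    text = tool_input["text"]
    if not isinstance(text, str) or not text.strip():
        raise ValueError("'text' must be a non-empty string")
    if len(text) > MAX_CHARS:
        raise ValueError(f"'text' must be at most {MAX_CHARS} characters")
    return text


def summarize_text(tool_input, opener=urllib.request.urlopen):
    """Hypothetical tool handler that runs in your application, outside the sandbox."""
    text = check_input(tool_input)
    # The application sets the URL, key, model, prompt, and token limit.
    # TOOL_MODEL and TOOL_API_KEY are hypothetical environment variables.
    body = {
        "model": os.environ["TOOL_MODEL"],
        "max_tokens": 512,
        "system": "Summarize the text that the user provides.",
        "messages": [{"role": "user", "content": text}],
    }
    request = urllib.request.Request(
        MESSAGES_URL,
        data=json.dumps(body).encode("utf-8"),
        headers={
            "x-api-key": os.environ["TOOL_API_KEY"],
            "anthropic-version": "2026-10-21",
            "content-type": "application/json",
        },
        method="POST",
    )
    with opener(request, timeout=60) as response:
        message = json.load(response)
    # Return only the text blocks of the reply.
    return "".join(block["text"] for block in message["content"] if block["type"] == "text")
```

    The tool stays narrow because the agent controls only the `text` field. It can’t choose the endpoint, model, or credential.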
  </Step>

  <Step title="Remove other organizations’ keys">
    Remove each API key that another organization owns from the places you checked in step 1.
  </Step>

  <Step title="Check the result">
    Repeat the search from step 1. Confirm that no sandbox code makes a call from your list and that no other organization’s API key remains.
  </Step>
</Steps>

## Trust another organization

If sandbox code has to use another organization’s credentials, you can add that organization to your list of trusted organizations. Its access tokens and API keys then work in your sandboxes the same way as those from the session’s organization. You still have to move these calls:

* [Calls that fail with a key from any organization](https://platform.claude.com/docs/en/managed-agents/limited-sandbox-api-calls/rejected-calls#calls-that-fail-with-a-key-from-any-organization)
* Calls that [trigger a Claude Code routine](https://platform.claude.com/docs/en/api/claude-code/routines-fire) in another organization, including a trusted one

The list of trusted organizations isn’t available, and you have to move the calls instead, if any of the following applies to the session’s organization:

* It has [HIPAA readiness](https://platform.claude.com/docs/en/manage-claude/api-and-data-retention#hipaa-readiness) turned on.
* It’s on [Claude Platform on AWS](https://platform.claude.com/docs/en/build-with-claude/claude-platform-on-aws).
* It’s on [Claude Models on Google Cloud (Anthropic managed)](https://platform.claude.com/docs/en/build-with-claude/claude-models-on-google-cloud/anthropic-managed).
* It belongs to a K-12 school or district.

<Warning>
  Malicious code in a sandbox can send your data to a trusted organization. Add only organizations that you trust with everything in your sandboxes.
</Warning>

Calls with a trusted organization’s credentials follow that organization’s data retention, encryption, and region settings. The agent’s tool settings, approvals, and budget don’t apply to them.

Adding an organization requires the [admin role](https://platform.claude.com/docs/en/manage-claude/admin-api#organization-roles-and-permissions) in the session’s organization. The other organization doesn’t have to do anything. To add an organization:

1. Find the ID of the organization that owns the credential, as in step 2 of [Find and move the calls](https://platform.claude.com/docs/en/managed-agents/limited-sandbox-api-calls/migration#find-and-move-the-calls).
2. On the [Security](https://platform.claude.com/settings/security) page in the Claude Console, add the ID under **Trusted organizations for sandboxes**. You can add up to 20.
3. Start a new session. Sandboxes that are already running don’t get the change.

## Remove the session organization’s keys

The steps in [Find and move the calls](https://platform.claude.com/docs/en/managed-agents/limited-sandbox-api-calls/migration#find-and-move-the-calls) leave keys from the session’s organization and your trusted organizations in place. As a separate job, move the remaining calls that use these keys out of the sandbox, and then remove the keys too, even if they are in a vault. For the reasons, see the security guide’s [Keep credentials in vaults](https://platform.claude.com/docs/en/managed-agents/secure-deployment#keep-credentials-in-vaults) section.

## More on Claude API restrictions

<CardGroup cols={3}>
  <Card title="Claude API restrictions in limited sandboxes" icon="shield" href="https://platform.claude.com/docs/en/managed-agents/limited-sandbox-api-calls">
    Check whether the restrictions affect your sandbox code
  </Card>

  <Card title="Troubleshoot Claude API calls from limited sandboxes" icon="wrench" href="https://platform.claude.com/docs/en/managed-agents/limited-sandbox-api-calls/troubleshooting">
    Match an error to its cause and fix
  </Card>

  <Card title="Claude API calls that fail from limited sandboxes" icon="list" href="https://platform.claude.com/docs/en/managed-agents/limited-sandbox-api-calls/rejected-calls">
    Look up calls that fail, their errors, and when the errors apply
  </Card>
</CardGroup>