---
title: Troubleshoot Claude API calls from limited sandboxes
url: https://platform.claude.com/docs/en/managed-agents/limited-sandbox-api-calls/troubleshooting
description: Match an error from a Claude API call in a limited cloud sandbox to its cause and fix.
featureMetadata:
  topic:
    title: Managed Agents
    url: https://platform.claude.com/docs/en/managed-agents/overview
  status: beta
  betaHeader: managed-agents-2026-04-01
---

These fixes apply to Claude API calls made by code in a `limited` cloud sandbox. Some errors depend on which organization owns the key. [How the Claude API restrictions work](https://platform.claude.com/docs/en/managed-agents/limited-sandbox-api-calls#how-the-claude-api-restrictions-work) defines what counts as another organization.

## A call with a valid key returns a 400 or 403 error

If the message appears in [Error messages](https://platform.claude.com/docs/en/managed-agents/limited-sandbox-api-calls/troubleshooting#error-messages), follow [Move Claude API calls out of limited sandboxes](https://platform.claude.com/docs/en/managed-agents/limited-sandbox-api-calls/migration). These errors come from the Claude API, so adding hostnames to `allowed_hosts` (`allowedHosts` in Java and PHP, `AllowedHosts` in C# and Go) does not fix them.

<Warning>
  Do not switch to `unrestricted` networking to fix these errors, even if the message ends by suggesting a sandbox with full or unrestricted network access. Move the calls out of the sandbox instead. With `unrestricted` networking, anything in the sandbox can leave it, as [Risks of unrestricted networking](https://platform.claude.com/docs/en/managed-agents/environments#risks-of-unrestricted-networking) explains.
</Warning>
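
The following minimal sketch shows one way to make this check in code. Every 400 and 403 message in [Error messages](https://platform.claude.com/docs/en/managed-agents/limited-sandbox-api-calls/troubleshooting#error-messages) contains one of three phrases, so the sketch looks for those. It assumes the response body is JSON with the text at `error.message`. The names `RESTRICTION_MARKERS`, `error_message`, and `next_step` are hypothetical.

```python
import json

# Phrases taken from the 400 and 403 rows of the Error messages table.
RESTRICTION_MARKERS = (
    "sandbox with restricted network access",
    "not allowed from this sandbox",
    "Access restricted by network policy",
)


def error_message(body: str) -> str:
    """Hypothetical helper: return the error text from a response body."""
    try:
        # Assumption: the body looks like {"error": {"message": "..."}}.
        return str(json.loads(body)["error"]["message"])
    except (ValueError, KeyError, TypeError):
        # The body is not JSON or has another shape, so use it as is.
        return body


def next_step(status: int, body: str) -> str:
    """Hypothetical helper: suggest a fix for a failed call."""
    message = error_message(body)
    if status in (400, 403) and any(m in message for m in RESTRICTION_MARKERS):
        # Changing allowed_hosts or the networking mode is not the fix here.
        return "Move the call out of the sandbox."
    return "Not a listed restriction: check other causes."


body = json.dumps(
    {"error": {"message": "Access restricted by network policy. Contact IT Administrator."}}
)
print(next_step(403, body))  # Move the call out of the sandbox.
```

The sketch ignores any text at the end of the message that suggests broader network access, so it never recommends `unrestricted` networking.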

## A file upload or download returns a 404 error

The message does not name the cause, so this error can look like a missing file. Check which organization owns the key, as in step 2 of [Find and move the calls](https://platform.claude.com/docs/en/managed-agents/limited-sandbox-api-calls/migration#find-and-move-the-calls). If another organization owns it, move the call out of the sandbox.
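
Because the response alone cannot tell these cases apart, any diagnosis needs the key's owner as a separate input. The following minimal sketch assumes you already looked that up. The function `diagnose_file_404` and its parameter are hypothetical.

```python
from typing import Optional


def diagnose_file_404(key_owned_by_other_org: Optional[bool]) -> str:
    """Hypothetical helper for a 404 on a file upload or download.

    Pass None if you have not yet checked which organization owns the key.
    """
    if key_owned_by_other_org is None:
        # The 404 message does not name the cause, so do not guess from it.
        return "Check which organization owns the key."
    if key_owned_by_other_org:
        return "Move the call out of the sandbox."
    # Assumption: with ownership ruled out, the file itself may be missing.
    return "Check whether the file exists."


print(diagnose_file_404(None))  # Check which organization owns the key.
print(diagnose_file_404(True))  # Move the call out of the sandbox.
```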

## A Messages API request can’t redeem a fallback credit

Move the call out of the sandbox. If the request fails with the 400 fallback credit error, you can also retry it without the credit. For the retry steps, see [Recovering from a rejected fallback credit retry](https://platform.claude.com/docs/en/build-with-claude/refusals-and-fallback/examples/recovering-from-a-rejected-fallback-credit-retry). Claude Code and the Claude Agent SDK retry without the credit for you.

In [best-effort mode](https://platform.claude.com/docs/en/api/beta/messages#beta_fallback_credit_token_param.mode), the API does not return this 400 error, and a retry without an appended assistant message runs at the normal price.
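
If your own code sends the request, the retry logic might look like the following minimal sketch. The field name `fallback_credit_token` is an assumption, so confirm it in the API reference. The functions `send_with_credit_recovery` and `fake_send` are hypothetical, and `fake_send` stands in for a real HTTP call. The sketch only drops the credit; the linked retry steps may require other changes to the request.

```python
from typing import Callable

# Fragment from the fallback credit row of the Error messages table.
CREDIT_ERROR = (
    "cannot be redeemed from a sandbox with restricted network access; "
    "retry without it"
)
# Assumption: the request field that carries the credit has this name.
CREDIT_FIELD = "fallback_credit_token"


def send_with_credit_recovery(
    send: Callable[[dict], tuple[int, str]], request: dict
) -> tuple[int, str]:
    """Hypothetical helper: retry once without the credit if it is rejected."""
    status, text = send(request)
    if status == 400 and CREDIT_ERROR in text and CREDIT_FIELD in request:
        # Build a copy so the caller's request stays unchanged.
        retry = {k: v for k, v in request.items() if k != CREDIT_FIELD}
        return send(retry)
    return status, text


def fake_send(request: dict) -> tuple[int, str]:
    """Hypothetical stub that rejects any request carrying a credit."""
    if CREDIT_FIELD in request:
        return 400, CREDIT_ERROR
    return 200, "ok"


request = {"messages": [], CREDIT_FIELD: "placeholder"}
print(send_with_credit_recovery(fake_send, request))  # (200, 'ok')
```

The sketch retries only when both the status and the message match, so other 400 errors reach the caller unchanged.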

## A 403 error names a blocked host

Check which hosts the environment allows, as [Networking in Cloud environment setup](https://platform.claude.com/docs/en/managed-agents/environments#networking) describes. This error is not one of the Claude API errors listed in [Error messages](https://platform.claude.com/docs/en/managed-agents/limited-sandbox-api-calls/troubleshooting#error-messages).
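
To find a gap, you can compare the URLs your code calls with the environment's `allowed_hosts`. The following minimal sketch lists each called host that does not appear by name in the list. The function `hosts_not_allowed` and the `example.com` hosts are hypothetical.

```python
from urllib.parse import urlsplit


def hosts_not_allowed(urls: list[str], allowed_hosts: list[str]) -> list[str]:
    """Hypothetical helper: list called hosts missing from allowed_hosts."""
    # urlsplit lowercases the hostname and returns None if the URL has no host.
    called = {urlsplit(url).hostname for url in urls} - {None}
    return sorted(called - set(allowed_hosts))


# Hypothetical URLs and allowlist.
urls = ["https://api.example.com/v1/items", "https://cdn.example.com/app.js"]
print(hosts_not_allowed(urls, ["api.example.com"]))  # ['cdn.example.com']
```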

## Error messages

The [Claude API calls that fail from limited sandboxes](https://platform.claude.com/docs/en/managed-agents/limited-sandbox-api-calls/rejected-calls) return these messages:

| Status | Message | Call |
| ----- | ----- | ----- |
| 400 | Includes `cannot be redeemed from a sandbox with restricted network access; retry without it` | Messages API requests that redeem a fallback credit |
| 400 | Starts with `Requests sent from a sandbox with restricted network access are not allowed to validate a credential.` | Requests that validate an `mcp_oauth` vault credential |
| 400 | Starts with `Requests sent from a sandbox with restricted network access are not allowed to use this endpoint.` | Other calls listed with 400 |
| 403 | Starts with `The organization that sent this request is not allowed from this sandbox.` | Vault or vault credential requests that fail because another organization owns the key |
| 403 | Starts with `Requests sent from a sandbox with restricted network access are not allowed to set` | Vault credential requests that fail because of what they set in `auth` (`Auth` in C# and Go) |
| 403 | Starts with `Requests sent from a sandbox with restricted network access are not allowed to use this endpoint.` | Requests that create or update a vault or vault credential |
| 403 | Starts with `This credential's organization is not allowed from this sandbox or network.` | Memory store, memory, or memory version requests that fail because another organization owns the key |
| 403 | Starts with `Requests sent from a sandbox with restricted network access are not allowed to create, change or delete memory stores or memories.` | Other memory store, memory, or memory version requests that make a change |
| 403 | `Access restricted by network policy. Contact IT Administrator.` | Other calls listed with 403 |
| 404 | Does not name the cause | File upload and download requests |
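
The table can be turned into a lookup, for example to sort errors in your logs. The following minimal sketch matches on both status and message, because the `use this endpoint` message appears with both 400 and 403. The messages come from the table; `RULES`, `match_row`, and the short labels are hypothetical.

```python
from typing import Optional

PREFIX = "Requests sent from a sandbox with restricted network access are not allowed to "

# Each rule is (status, match type, text from the table, hypothetical label).
RULES = [
    (400, "includes",
     "cannot be redeemed from a sandbox with restricted network access; retry without it",
     "fallback credit"),
    (400, "starts", PREFIX + "validate a credential.", "mcp_oauth validation"),
    (400, "starts", PREFIX + "use this endpoint.", "other 400 call"),
    (403, "starts",
     "The organization that sent this request is not allowed from this sandbox.",
     "vault: other organization"),
    (403, "starts", PREFIX + "set", "vault credential: auth"),
    (403, "starts", PREFIX + "use this endpoint.", "vault: create or update"),
    (403, "starts",
     "This credential's organization is not allowed from this sandbox or network.",
     "memory: other organization"),
    (403, "starts", PREFIX + "create, change or delete memory stores or memories.",
     "memory: change"),
    (403, "equals", "Access restricted by network policy. Contact IT Administrator.",
     "other 403 call"),
]

MATCHERS = {
    "includes": lambda message, text: text in message,
    "starts": lambda message, text: message.startswith(text),
    "equals": lambda message, text: message == text,
}


def match_row(status: int, message: str) -> Optional[str]:
    """Hypothetical helper: return the label of the matching row, or None."""
    for rule_status, kind, text, label in RULES:
        if status == rule_status and MATCHERS[kind](message, text):
            return label
    return None


print(match_row(400, PREFIX + "use this endpoint."))  # other 400 call
print(match_row(403, PREFIX + "use this endpoint."))  # vault: create or update
```

The sketch has no rule for the 404 row, because that message does not name the cause. A `None` result for a 404 on a file request does not rule out a restriction.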

## More on Claude API restrictions

<CardGroup cols={3}>
  <Card title="Claude API restrictions in limited sandboxes" icon="shield" href="https://platform.claude.com/docs/en/managed-agents/limited-sandbox-api-calls">
    Check whether the restrictions affect your sandbox code
  </Card>

  <Card title="Move Claude API calls out of limited sandboxes" icon="arrow-right" href="https://platform.claude.com/docs/en/managed-agents/limited-sandbox-api-calls/migration">
    Find the calls in your sandbox code and move them
  </Card>

  <Card title="Claude API calls that fail from limited sandboxes" icon="list" href="https://platform.claude.com/docs/en/managed-agents/limited-sandbox-api-calls/rejected-calls">
    Look up calls that fail, their errors, and when the errors apply
  </Card>
</CardGroup>
